# Freeform — Build Your Own

You have your own use case in mind. Here's a blank canvas with the full component library.

---

## What's different about this breakout

The other breakouts give you a pre-configured starting point (tools selected, prompt written, mock data supplied). This one gives you **nothing pre-selected**: `config.py` contains only commented-out stubs and an empty system prompt.

The tradeoff: more freedom, more work. You'll need to:

1. Pick your tool categories and sub-agents
2. Write a system prompt from scratch
3. Either copy mock data from another breakout or write your own

---

## How to run

From the repo root:

```bash
./workshop breakout freeform
```

Until you write a system prompt, the runner will warn you that it's empty. That's your cue to fill in `config.py`.

---

## Suggested approach

Rather than designing everything up front, build in small steps:

1. **Start minimal.** Uncomment one tool category and write a three-sentence prompt. Run it.
2. **Add one thing at a time.** One more tool category, or one sub-agent, or one more paragraph of prompt. Run again.
3. **Iterate on the prompt more than the components.** In most cases the component selection stabilizes quickly and the real work is prompt tuning.
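
One way to stick to a single change per run is to snapshot `config.py` before each run and look at the diff. Here's a minimal sketch; `snapshot_config` and the snapshot directory are hypothetical (not part of the workshop tooling), and the config path in the usage comment is assumed from this breakout's location.

```bash
# Hypothetical helper: print what changed since the last snapshot, then save a new one.
snapshot_config() {
  local config="$1" dir="$2" n
  mkdir -p "$dir"

  # Count existing snapshots; the arithmetic expansion strips any padding from wc.
  n=$(find "$dir" -name 'config.*.py' | wc -l)
  n=$((n))

  # diff exits non-zero when the files differ, which is the normal case here.
  if [ "$n" -gt 0 ]; then
    diff -u "$dir/config.$n.py" "$config" || true
  fi

  cp "$config" "$dir/config.$((n + 1)).py"
}

# Usage from the repo root (paths are assumptions):
#   snapshot_config 02-breakouts/freeform/config.py /tmp/freeform-snapshots
#   ./workshop breakout freeform
```

If the diff shows more than one change, it gets harder to tell which one caused a difference in the agent's behavior.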

The other breakouts' configs are worth mining for patterns, especially their system prompts.
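
A quick way to skim them side by side is to search every sibling config for a keyword. This sketch assumes each breakout keeps its `config.py` at `02-breakouts/<name>/config.py`; `mine_configs` is a hypothetical helper, and `prompt` is only a guess at a useful search term.

```bash
# Hypothetical helper: show matches for a pattern in every breakout config except freeform's.
# Assumption: configs live at <root>/<breakout>/config.py.
mine_configs() {
  local root="$1" pattern="$2" config
  for config in "$root"/*/config.py; do
    [ -f "$config" ] || continue   # skip the literal glob when nothing matches
    if [ "$config" != "$root/freeform/config.py" ]; then
      # Case-insensitive match with file name, line number, and 5 lines of trailing context.
      grep -H -n -i -A 5 -e "$pattern" "$config" || true
    fi
  done
}

# Usage from the repo root:
#   mine_configs 02-breakouts prompt
```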

---

## Ideas if you're stuck

- **Sales ops agent**: `knowledge` + `support` tools for customer research and CRM context
- **HR / people-ops agent**: `knowledge` for policy docs, `schedule` for interview coordination, `memory` for candidate history
- **Compliance review agent**: `knowledge` tools + `verifier` sub-agent to check documents against policy
- **Release notes writer**: `code` tools to read changelogs, `writer` sub-agent for polish
- **Internal help desk**: a lighter version of customer-support, aimed at employee questions

---

## Data

See [`data/README.md`](./data/README.md) for the JSON file shapes each tool category expects. Fastest path: `cp` the data directory from a breakout that's close to your use case, then edit the copied files.
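
A minimal sketch of that copy step, assuming each breakout stores its mock data as flat `*.json` files in its own `data/` directory. `seed_data` is a hypothetical helper, and the `customer-support` directory name in the usage comment is an assumption.

```bash
# Hypothetical helper: copy JSON mock data from one breakout directory to another.
# Assumption: data files sit directly in <breakout>/data/ (no subdirectories).
seed_data() {
  local src="$1/data" dest="$2/data" file name
  mkdir -p "$dest"
  for file in "$src"/*.json; do
    [ -f "$file" ] || continue   # skip the literal glob when nothing matches
    name="${file##*/}"
    # Leave existing files alone so a re-run doesn't overwrite your edits.
    if [ ! -e "$dest/$name" ]; then
      cp "$file" "$dest/$name"
      echo "copied $name"
    fi
  done
}

# Usage from the repo root (source directory name is an assumption):
#   seed_data 02-breakouts/customer-support 02-breakouts/freeform
```

Copying only the JSON files, rather than the whole directory, keeps this breakout's `data/README.md` intact even if the source breakout has a file with the same name.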
