# Freeform breakout — data directory

This directory intentionally ships with no data files. Add JSON files here to supply data to the tool categories you enable.

## Expected file shapes per category

**`knowledge`** → `knowledge_base.json` and/or `documents.json`:
```json
[{"id": "...", "title": "...", "body": "...", "tags": ["..."]}]
```
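
A minimal sketch of a filled-in `knowledge_base.json`. All values are hypothetical placeholders, including the `kb-001` ID style, since the shape above does not prescribe one. It writes to a scratch directory so existing files are not overwritten.

```bash
# Scratch directory; copy the file into this data directory once it looks right.
out="$(mktemp -d)"

# Hypothetical entry: the ID format and all text are made up for illustration.
cat > "$out/knowledge_base.json" <<'EOF'
[
  {
    "id": "kb-001",
    "title": "Resetting a password",
    "body": "Open the account settings page and choose the reset option.",
    "tags": ["account", "password"]
  }
]
EOF
```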

**`schedule`** → `calendar.json`:
```json
[{"date": "YYYY-MM-DD", "time": "HH:MM", "title": "...", "attendees": ["..."], "notes": "..."}]
```
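
A rough way to catch dates that do not follow `YYYY-MM-DD`, sketched against a hypothetical `calendar.json`. The events are made up, and reading `HH:MM` as 24-hour time is an assumption.

```bash
out="$(mktemp -d)"

# Hypothetical events; 24-hour times are an assumption.
cat > "$out/calendar.json" <<'EOF'
[
  {"date": "2025-03-10", "time": "09:30", "title": "Standup", "attendees": ["sam"], "notes": ""},
  {"date": "2025-03-11", "time": "14:00", "title": "Planning", "attendees": ["sam", "lee"], "notes": "Bring estimates"}
]
EOF

# Extract each "date" field and count the ones not shaped like YYYY-MM-DD.
# grep -c exits non-zero when the count is 0, so `|| true` keeps that from being an error.
bad_dates="$(grep -o '"date": *"[^"]*"' "$out/calendar.json" \
  | grep -Evc '"[0-9]{4}-[0-9]{2}-[0-9]{2}"$' || true)"
echo "malformed dates: $bad_dates"   # prints: malformed dates: 0
```

This checks only the shape, so an impossible date such as `2025-13-40` still passes.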

**`support`** → `customers.json`, `tickets.json` (each array goes in its own file; the `//` lines are labels only, since JSON does not allow comments):
```jsonc
// customers.json
[{"id": "C-...", "email": "...", "name": "...", "plan": "...", "status": "...", "notes": "..."}]
// tickets.json
[{"id": "T-...", "customer_id": "C-...", "subject": "...", "status": "open", "priority": "...", "thread": [{"from": "...", "at": "...", "body": "..."}]}]
```
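
The shared `C-` prefix suggests that a ticket's `customer_id` refers to a customer's `id`. Assuming that, here is a small sketch that lists tickets' customer IDs with no matching customer. The records are hypothetical, and `C-999` is deliberately missing from `customers.json`.

```bash
out="$(mktemp -d)"

# Hypothetical records for illustration.
cat > "$out/customers.json" <<'EOF'
[{"id": "C-100", "email": "ana@example.com", "name": "Ana", "plan": "basic", "status": "active", "notes": ""}]
EOF
cat > "$out/tickets.json" <<'EOF'
[
  {"id": "T-1", "customer_id": "C-100", "subject": "Login issue", "status": "open", "priority": "high", "thread": []},
  {"id": "T-2", "customer_id": "C-999", "subject": "Refund", "status": "open", "priority": "low", "thread": []}
]
EOF

# Assumption: tickets.customer_id should match some customers.id.
# Field 4 of a '"key": "value"' match split on double quotes is the value.
grep -o '"id": *"[^"]*"' "$out/customers.json" | cut -d'"' -f4 | sort -u > "$out/known.txt"
grep -o '"customer_id": *"[^"]*"' "$out/tickets.json" | cut -d'"' -f4 | sort -u > "$out/referenced.txt"

# comm -23 keeps lines that appear only in the first file.
orphans="$(comm -23 "$out/referenced.txt" "$out/known.txt")"
echo "unknown customer IDs: $orphans"   # prints: unknown customer IDs: C-999
```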

**`ops`** → `services.json`, `alerts.json`, `runbooks.json` (one array per file, without the `//` labels; for `status` and `severity`, pick one of the `|`-separated values):
```jsonc
// services.json
[{"name": "...", "status": "healthy|degraded|down", "dependencies": ["..."], "current_alerts": ["..."], "last_deploy": "..."}]
// alerts.json
[{"fired_at": "...", "service": "...", "severity": "info|warning|critical", "message": "..."}]
// runbooks.json
[{"id": "RB-...", "title": "...", "summary": "...", "steps": ["...", "..."]}]
```
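
A quick sketch for spotting `status` and `severity` values outside the listed options. The services, the alert, and the ISO 8601 timestamps are hypothetical; `current_alerts` is left empty because the shape above does not say what its entries refer to.

```bash
out="$(mktemp -d)"

# Hypothetical records; the timestamp format is an assumption.
# "unstable" is deliberately not one of the listed status values.
cat > "$out/services.json" <<'EOF'
[
  {"name": "db", "status": "healthy", "dependencies": [], "current_alerts": [], "last_deploy": "2025-03-01T10:00:00Z"},
  {"name": "api", "status": "unstable", "dependencies": ["db"], "current_alerts": [], "last_deploy": "2025-03-02T12:00:00Z"}
]
EOF
cat > "$out/alerts.json" <<'EOF'
[{"fired_at": "2025-03-02T12:05:00Z", "service": "api", "severity": "warning", "message": "Latency is elevated"}]
EOF

# Hypothetical helper: print values of field $2 in file $1 that do not exactly match pattern $3.
unexpected_values() {
  grep -o "\"$2\": *\"[^\"]*\"" "$1" | cut -d'"' -f4 | grep -Evx "$3" || true
}

bad_status="$(unexpected_values "$out/services.json" status 'healthy|degraded|down')"
bad_severity="$(unexpected_values "$out/alerts.json" severity 'info|warning|critical')"
echo "unexpected status: ${bad_status:-none}"       # prints: unexpected status: unstable
echo "unexpected severity: ${bad_severity:-none}"   # prints: unexpected severity: none
```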

**`code`** → point `DATA_DIR` at a real code directory instead of this one.

**`memory`** → no file to provide; `memory_store.json` is created automatically at runtime.

---

## Easiest path

Copy the data directory from another breakout that's close to your use case:

```bash
cp ../customer-support/data/* .
```

Then edit the JSON to match your scenario.
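
Hand edits can easily introduce a trailing comma or a stray comment, and neither is valid JSON. One way to check every file afterward, assuming `python3` is installed (`check_json` is a hypothetical helper name):

```bash
# Hypothetical helper: report whether each *.json file in directory $1 parses.
# Assumes python3 is on PATH. Returns non-zero if any file is invalid.
check_json() {
  rc=0
  for f in "$1"/*.json; do
    [ -e "$f" ] || continue   # skip the literal pattern when nothing matches
    if python3 -m json.tool "$f" > /dev/null 2>&1; then
      echo "ok: $f"
    else
      echo "invalid: $f"
      rc=1
    fi
  done
  return "$rc"
}

check_json . || echo "fix the files marked invalid"
```

This confirms only that the files parse, not that they contain the expected fields.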
